---
allowed-tools: Bash(git checkout --branch:*), Bash(git add:*), Bash(git status:*), Bash(git push:*), Bash(git commit:*), Bash(gh pr create:*)
description: Commit, push, and open a PR
---

## Context

- Current git status: !`git status`
- Current git diff (staged and unstaged changes): !`git diff HEAD`
- Current branch: !`git branch --show-current`

## Your task

Based on the above changes:
1. Create a new branch if the current branch is `main`
2. Create a single commit with a message that describes the changes
3. Push the branch to origin
4. Create a pull request using `gh pr create`
5. You have the capability to call multiple tools in a single response. You MUST do all of the above in a single message. Do not use any other tools or do anything else. Do not send any other text or messages besides these tool calls.
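
For reference, the branch, commit, push, and PR steps can be sketched as the shell function below. It is a minimal sketch of the command order, not a script to run as-is. The function name `commit_push_pr` and the variables `NEW_BRANCH`, `COMMIT_MSG`, and `PR_BODY` are hypothetical. Staging everything with `git add -A` and reusing the commit message as the PR title are assumptions.

```shell
# Hypothetical helper: groups the steps in order and stops at the first failure.
# Assumed inputs (hypothetical names): NEW_BRANCH, COMMIT_MSG, PR_BODY.
commit_push_pr() {
  current_branch="$(git branch --show-current)" || return 1

  # Step 1: branch off only when currently on main.
  if [ "$current_branch" = "main" ]; then
    git checkout -b "$NEW_BRANCH" || return 1
  fi

  # Step 2: one commit. Assumption: all changes, including untracked files, belong in it.
  git add -A || return 1
  git commit -m "$COMMIT_MSG" || return 1

  # Step 3: push the checked-out branch to origin and set its upstream.
  git push -u origin HEAD || return 1

  # Step 4: open the PR. Assumption: the commit message doubles as the title.
  gh pr create --title "$COMMIT_MSG" --body "$PR_BODY"
}
```

Pushing `HEAD` covers both cases (a newly created branch or an existing one), and passing `--title` and `--body` keeps `gh pr create` from prompting for them.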
