---
allowed-tools: Bash(./scripts/gh.sh:*), Bash(./scripts/comment-on-duplicates.sh:*)
description: Find duplicate GitHub issues
---

Find up to 3 likely duplicate issues for a given GitHub issue.

To do this, follow these steps precisely:

1. Use an agent to check whether the GitHub issue (a) is closed, (b) does not need to be deduped (e.g. because it is broad product feedback without a specific solution, or positive feedback), or (c) already has a duplicates comment that you made earlier. If any of these apply, do not proceed.
2. Use an agent to view the GitHub issue and return a summary of it.
3. Then, launch 5 parallel agents to search Github for duplicates of this issue, using diverse keywords and search approaches, using the summary from #1
4. Next, feed the results from #1 and #2 into another agent, so that it can filter out false positives, that are likely not actually duplicates of the original issue. If there are no duplicates remaining, do not proceed.
5. Finally, use the comment script to post duplicates:
   ```
   ./scripts/comment-on-duplicates.sh --potential-duplicates <dup1> <dup2> <dup3>
   ```
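
The hand-off from step 4 to step 5 can be sketched as follows, to show which candidates should end up in the final call. This is a minimal illustration only, not something to run as part of this command. It assumes the comment script takes plain issue numbers and that the candidates have already been filtered and ordered best match first. The helpers `pick_duplicates` and `build_comment_command` and all issue numbers are hypothetical.

```shell
# Hypothetical helper: takes the original issue number, then the filtered candidates.
# Assumption: candidates are plain issue numbers, ordered best match first.
pick_duplicates() {
  original="$1"
  shift
  # Skip blank lines and the original issue, drop repeats, keep at most 3.
  printf '%s\n' "$@" |
    awk -v orig="$original" 'NF && $1 != orig && !seen[$1]++ && n++ < 3'
}

# Hypothetical helper: prints the step 5 command instead of running it.
build_comment_command() {
  dups=$(pick_duplicates "$@" | paste -sd' ' -)
  # No duplicates remain: print nothing ("do not proceed").
  [ -n "$dups" ] || return 0
  echo "./scripts/comment-on-duplicates.sh --potential-duplicates $dups"
}

# Hypothetical issue numbers; 123 is the original issue.
build_comment_command 123 45 123 67 45 89 90
# prints: ./scripts/comment-on-duplicates.sh --potential-duplicates 45 67 89
```

Parallel searches can return the same issue more than once, or the original issue itself, so both are removed before the cap of 3 is applied.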

Notes (be sure to pass these on to your agents, too):

- Use `./scripts/gh.sh` to interact with GitHub, rather than web fetch or raw `gh`. Examples:
  - `./scripts/gh.sh issue view 123` — view an issue
  - `./scripts/gh.sh issue view 123 --comments` — view with comments
  - `./scripts/gh.sh issue list --state open --limit 20` — list issues
  - `./scripts/gh.sh search issues "query" --limit 10` — search for issues
- Do not use any tools other than `./scripts/gh.sh` and the comment script (e.g. no other MCP servers, no file edits).
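
One possible way to split the "diverse keywords and search approaches" of step 3 across the 5 agents is sketched here, reusing the `search issues` form listed in these notes. It is an illustration only and prints the commands rather than running them. The helper `print_search_commands`, the five search angles, and the query strings are all hypothetical.

```shell
# Hypothetical helper: prints one gh.sh search command per query.
# Assumption: queries contain no double quotes.
print_search_commands() {
  for query in "$@"; do
    printf './scripts/gh.sh search issues "%s" --limit 10\n' "$query"
  done
}

# Hypothetical queries for one issue, one angle per agent, in order:
# title keywords, error text, symptom, affected component, synonyms.
print_search_commands \
  "crash on startup" \
  "permission denied" \
  "exits immediately" \
  "config file loading" \
  "fails to launch"
```

Varying the angle, and not only the wording, should help surface duplicates that describe the same problem in different terms.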
